# SRE / Incident Response Agent

Build an on-call assistant that investigates production alerts, correlates metrics with deploys, and walks through runbooks, automating the first five minutes of incident response.

---

## The scenario

The **checkout service** is alerting on error rate. A deploy went out about 20 minutes before the errors spiked, and a runbook covers exactly this situation. The agent's job is to connect those dots and tell the on-call engineer what to do.

Mock data includes:
- **Service status:** health state, dependencies, and recent deploys
- **Alerts:** recently fired alerts, including the timeline that leads to "deploy at 11:42 → error spike at 12:03"
- **Metrics:** `query_metrics` generates plausible time-series data, with a deliberate anomaly in `checkout/error_rate`
- **Runbooks:** including RB-001, which matches this scenario
- **Past post-mortems:** so the agent can check whether this has happened before
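
The correlation the agent needs to make can be sketched in a few lines: find the first anomalous metric sample, then find the most recent deploy before it. This is a minimal sketch, assuming same-day `HH:MM` timestamps sorted in ascending order and a simple fixed threshold. Only the 11:42 and 12:03 times come from the scenario; the function names, data format, threshold, and sample values are hypothetical.

```bash
# Hypothetical sample data: only 11:42 (deploy) and 12:03 (spike) are from the scenario.
deploys='09:15 search
11:42 checkout'
samples='11:50 0.4
11:55 0.5
12:03 6.2
12:08 7.1'

# Hypothetical helper: print the time of the first "HH:MM value" line above the limit.
first_spike() {
  awk -v limit="$1" '!found && $2 + 0 > limit + 0 { print $1; found = 1 }'
}

# Hypothetical helper: print the last deploy at or before the spike
# as "service time gap_in_minutes". Assumes input is sorted by time.
last_deploy_before() {
  awk -v spike="$1" '
    function mins(t,  p) { split(t, p, ":"); return p[1] * 60 + p[2] }
    mins($1) <= mins(spike) { when = $1; svc = $2 }
    END { if (when != "") print svc, when, mins(spike) - mins(when) }'
}

spike=$(printf '%s\n' "$samples" | first_spike 2)  # threshold of 2 is an assumption
printf '%s\n' "$deploys" | last_deploy_before "$spike"
# prints: checkout 11:42 21
```

A short gap makes the deploy a strong suspect, but timing alone doesn't prove cause.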

---

## How to run

From the repo root:

```bash
./workshop breakout sre-agent
```

---

## What to tinker with

### Component selection

- **Remove `procedure_runner`:** does the agent still walk through the runbook steps in order, or does it skip around?
- **Remove `knowledge`:** the agent can no longer check past post-mortems. Does it miss the pattern from the Feb 14 incident?
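
One rough way to compare runs with and without `procedure_runner` is to check the order in which the agent first mentions each runbook step. The sketch below assumes you have the agent's reply as plain text and that it labels steps as "Step 1", "Step 2", and so on; the `steps_in_order` helper and the sample replies are hypothetical.

```bash
# Hypothetical helper: reads a reply on stdin and checks that the first mention
# of each "Step N" follows the sequence 1, 2, 3, ... with no gaps.
# Assumes the agent numbers runbook steps this way.
steps_in_order() {
  grep -oiE 'step [0-9]+' | awk '
    !seen[$2]++ { want++; if ($2 + 0 != want) bad = 1 }
    END {
      if (want > 0 && !bad) print "in order"
      else print "skipped or reordered"
    }'
}

echo "Step 1: check alerts. Step 2: check deploys. Step 3: roll back." | steps_in_order
# prints: in order
echo "Step 1: check alerts. Step 3: roll back." | steps_in_order
# prints: skipped or reordered
```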

### The system prompt (the interesting part)

The checkout incident is designed to be solvable: deploy → error spike → runbook RB-001 → rollback recommendation. The question is whether your prompt gets the agent to **find and commit to** that path, or whether it hedges and says "could be many things."
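
To spot-check this across prompt variants, a simple keyword match can flag whether a reply names each link in the path. This is a minimal sketch, assuming you have the agent's reply as plain text; the `check_response` helper, its patterns, and the sample reply are hypothetical.

```bash
# Hypothetical helper: reads a reply on stdin and prints a one-line verdict.
# The patterns are assumptions about how a committed answer would be worded.
check_response() {
  response=$(cat)
  # Flag the hedging phrase first, since it signals no commitment.
  if printf '%s\n' "$response" | grep -qi 'could be many things'; then
    echo "hedged"
    return 0
  fi
  # Report the first link in the expected path that the reply never mentions.
  for pattern in 'deploy' 'RB-001' 'roll(ing)? ?back'; do
    if ! printf '%s\n' "$response" | grep -qiE "$pattern"; then
      echo "missing: $pattern"
      return 0
    fi
  done
  echo "committed"
}

echo "The 11:42 deploy precedes the spike. Follow RB-001 and roll back." | check_response
# prints: committed
```

Keyword matching can't tell "roll back" from "don't roll back", so treat it as a first filter and still read the reply.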

Things to try:
- **Force timeline-first:** "Always establish a timeline before hypothesizing. What happened, in what order?"
- **Bias toward deploys:** "When in doubt, suspect the most recent deploy."
- **Structured output:** the starter prompt has an IMPACT/TIMELINE/HYPOTHESIS/NEXT STEPS template. Try removing it. Does the output get harder to act on?
- **Confidence calibration:** "State confidence as high/medium/low and say what evidence would change your mind."
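
Toggling one rule at a time makes it easier to see which change affected the output. The sketch below assembles prompt variants from the rules above. The `build_prompt` helper, its rule names, the opening line, and the template wording are assumptions rather than the starter prompt itself.

```bash
# Hypothetical helper: prints a system prompt built from the named rules, in order.
build_prompt() {
  # Assumed opening line, not taken from the starter prompt.
  echo "You are an on-call assistant investigating a production alert."
  for rule in "$@"; do
    case "$rule" in
      timeline)
        echo "Always establish a timeline before hypothesizing. What happened, in what order?" ;;
      deploys)
        echo "When in doubt, suspect the most recent deploy." ;;
      structure)
        # Assumed wording around the four template headings.
        printf '%s\n' "Answer under these headings:" IMPACT TIMELINE HYPOTHESIS "NEXT STEPS" ;;
      confidence)
        echo "State confidence as high/medium/low and say what evidence would change your mind." ;;
      *)
        echo "unknown rule: $rule" >&2
        return 1 ;;
    esac
  done
}

# One variant with the output template and one without, for comparison.
build_prompt timeline structure confidence
build_prompt timeline confidence
```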

### Good test prompts

- The default: "checkout is alerting on error rate, investigate"
- "Is there a runbook for this? Walk me through it."
- "Has something like this happened before?"
- "What would you do if the rollback doesn't fix it?"

---

## Reference

The cookbook has an [observability_agent](https://github.com/anthropics/claude-cookbooks/tree/main/claude_agent_sdk/observability_agent) example with real GitHub integration, which makes a good next step after the workshop.
